# lua-lsp

Lua language server plugin for Claude Code, providing code intelligence and diagnostics for Lua files.

## Supported Extensions
`.lua`

## Installation

### Via Homebrew (macOS)
```bash
brew install lua-language-server
```

### Via package manager (Linux)
```bash
# Ubuntu/Debian (via snap)
sudo snap install lua-language-server --classic

# Arch Linux
sudo pacman -S lua-language-server

# Fedora
sudo dnf install lua-language-server
```
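
After installing with any of the package managers above, it can help to confirm that the executable is reachable. This is a minimal sketch, assuming the plugin launches the server by the name `lua-language-server` from your `PATH`; the helper `check_on_path` is hypothetical.

```bash
# check_on_path is a hypothetical helper: it prints where a command
# resolves, or prints an error and returns 1 if it is not on PATH.
check_on_path() {
  if resolved="$(command -v "$1")"; then
    echo "found: $resolved"
  else
    echo "missing: $1 is not on PATH" >&2
    return 1
  fi
}

# Assumption: the plugin looks the server up under this name.
check_on_path lua-language-server || echo "Add the install directory to PATH and retry."
```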

### Manual Installation
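Download the pre-built archive for your platform from the [releases page](https://github.com/LuaLS/lua-language-server/releases), extract it, and make the `lua-language-server` executable available on your `PATH`.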
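
One way to set up a downloaded release on macOS or Linux is sketched here, assuming it is a `.tar.gz` archive with the executable at `bin/lua-language-server`. The helper `install_luals`, the archive name, and the target directories are hypothetical.

```bash
# install_luals is a hypothetical helper.
# Arguments: archive path, absolute install directory, directory on PATH.
install_luals() {
  mkdir -p "$2" "$3" &&
    # Assumption: the archive unpacks with bin/ at its top level.
    tar -xzf "$1" -C "$2" &&
    # Write a small wrapper that forwards all arguments to the real executable.
    printf '#!/bin/sh\nexec "%s/bin/lua-language-server" "$@"\n' "$2" \
      > "$3/lua-language-server" &&
    chmod +x "$3/lua-language-server"
}

# Example call (hypothetical archive name and directories):
# install_luals ./ARCHIVE.tar.gz "$HOME/.local/share/lua-language-server" "$HOME/.local/bin"
```

The wrapper script leaves the executable inside its extracted directory, so it stays next to the files it shipped with instead of being copied out on its own.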

## More Information
- [Lua Language Server GitHub](https://github.com/LuaLS/lua-language-server)
- [Documentation](https://luals.github.io/)
